# servers/

Source for customer-hosted MCP servers: standalone deployables for data that never leaves the customer's network (clearinghouse 835 remittance files, eligibility data).

Packages here follow the `modelcontextprotocol/servers` convention: each is runnable via `npx` (npm) or `uvx` (PyPI) and is referenced through the `command` field in a plugin's `.mcp.json`. They are npm/PyPI artifacts, not installable plugins.
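
A minimal sketch of how a plugin's `.mcp.json` might reference such packages, assuming the common `mcpServers` layout with `command` and `args` fields. The server keys and package names are placeholders, not published packages; JSON has no comments, so each one carries a `hypothetical-` prefix instead.

```json
{
  "mcpServers": {
    "hypothetical-835": {
      "command": "npx",
      "args": ["-y", "hypothetical-835-server"]
    },
    "hypothetical-eligibility": {
      "command": "uvx",
      "args": ["hypothetical-eligibility-server"]
    }
  }
}
```

In this layout the plugin carries only the reference: `npx` or `uvx` fetches the package and runs it on the customer's host (`-y` skips the `npx` install prompt).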

Nothing here yet. (The FHIR connector ships bundled inside the healthcare plugin instead; see `plugins/healthcare/servers/`.)
